# tools

`tfcompat/` is the breaking-change check that the `breaking-changes` CI job runs on every pull request.
It builds the provider from both the base and the head, then runs `terraform validate` and `terraform plan` on the same configurations under each build. It fails if the head build rejects, replaces, or changes something that the base build did not.
It runs offline and applies nothing.
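
The check fails if the head rejects, replaces, or changes something that the base did not. This is a minimal sketch of that idea, not how `tfcompat` is implemented. The one-finding-per-line format, the file names, and the configuration and resource names are all hypothetical.

```sh
# Hypothetical format: one "<config> <outcome> <resource>" finding per line.
dir=$(mktemp -d)

# Made-up findings under the base build. comm needs sorted input.
printf '%s\n' 'config_a update example_thing.x' | sort -u > "$dir/base.txt"

# Made-up findings under the head build: the same update plus a new replace.
printf '%s\n' 'config_a update example_thing.x' \
  'config_b replace example_thing.y' | sort -u > "$dir/head.txt"

# -13 hides lines only in base and lines in both, leaving lines only in head.
regressions=$(comm -13 "$dir/base.txt" "$dir/head.txt")
rm -rf "$dir"

if [ -n "$regressions" ]; then
  echo "breaking: $regressions" # prints "breaking: config_b replace example_thing.y"
else
  echo "compatible"
fi
```

In this sketch the update to `example_thing.x` is not reported, because the base already planned it.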

To run it, you need Go and Terraform 1.15 or later. From the repository root, run:

```sh
git worktree add ../base origin/main # or the branch your change targets
go run -C tools/tfcompat ./cmd/tfcompat -seeds "$PWD/tools/tfcompat/seeds.json" "$PWD/../base" "$PWD"
```

Exit code 0 means the head is compatible, 1 means the check found a breaking change or a path it could not test, and 2 means the tool could not run.
When you add a provider setting for AWS or Google Cloud, add an entry to `tfcompat/seeds.json`.
[`tfcompat/README.md`](tfcompat/README.md) explains how the check works and what it cannot detect.
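
`go run` does not pass through the exit code of the program it runs, so a script that needs to tell 1 from 2 can build the binary first. This is a minimal sketch, assuming the `../base` worktree already exists. `explain_exit` and `check_compat` are hypothetical helpers, not part of this repository.

```sh
# Hypothetical helper: run a command, describe its exit code, and return that code.
explain_exit() {
  status=0
  "$@" || status=$?
  case "$status" in
    0) echo "compatible" ;;
    1) echo "breaking change, or a path it could not test" ;;
    2) echo "the tool could not run" ;;
    *) echo "unexpected exit code $status" ;;
  esac
  return "$status"
}

# Hypothetical helper: build tfcompat into a temporary directory and run it.
# The body is a subshell, so cd and trap do not affect the caller.
check_compat() (
  root=$PWD # assumes it is called from the repository root
  bin_dir=$(mktemp -d) || exit 2
  trap 'rm -rf "$bin_dir"' EXIT
  cd tools/tfcompat || exit 2 # the same working directory that go run -C uses
  go build -o "$bin_dir/tfcompat" ./cmd/tfcompat || exit 2
  explain_exit "$bin_dir/tfcompat" -seeds "$root/tools/tfcompat/seeds.json" "$root/../base" "$root"
)
```

After defining both functions, run `check_compat` from the repository root. It treats a failed build as exit code 2, since the tool never ran.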
